# mcp-tunnels

Connect Claude to an MCP server running inside your private network through an
Anthropic MCP tunnel, with no inbound ports, no public exposure, and no IP
allowlisting on your origin. Traffic flows over an outbound-only connection.
For details, see the
[MCP tunnels](https://platform.claude.com/docs/en/agents-and-tools/mcp-tunnels/overview)
docs.

## Commands

### `/create-docker-mcp-tunnel [deployment-dir]`

Runs the MCP tunnels
[**quickstart**](https://platform.claude.com/docs/en/agents-and-tools/mcp-tunnels/quickstart)
end to end on your machine, using Docker Compose with manually supplied
credentials (the shortest path for local testing). It walks you through the
steps only you can do in the Claude Console and runs everything else for you:

1. **Preflight**: checks Docker, Docker Compose, OpenSSL, and outbound
   connectivity.
2. **Create the tunnel** (Console): you create it and copy the domain; the
   token stays out of the chat and goes into a locked-down, gitignored `.env`.
3. **Certificates**: generates a CA and a server certificate with OpenSSL,
   with the exact extensions the tunnel requires.
4. **Register the CA** (Console): you upload `ca.crt`, and the tunnel's status
   changes to Active.
5. **Upstream**: scaffolds a verifiable FastMCP sample server, or wires up an
   MCP server you already have.
6. **Proxy config + Compose**: writes `mcp-proxy.yaml` and a
   `docker-compose.yaml` with digest-pinned images and the cloudflared agent.
7. **Start and verify**: brings the stack up and checks the proxy and tunnel
   logs.
8. **Call it from Claude**: shows you how to reach the server from Managed
   Agents and the Messages API.
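
To show roughly what steps 2 and 3 produce on disk, here is a minimal sketch,
not the command's actual script. The helpers `write_env` and `make_certs` are
hypothetical. The `TUNNEL_TOKEN` variable, the `tls.crt` file name, the key
sizes, the validity periods, the SAN entries, and the extension set all
follow the quickstart.

```bash
# Hypothetical helper: read the token from stdin (keeping it out of argv and
# shell history) and store it in an owner-only, gitignored .env.
write_env() (
  cd "$1" || exit 1
  IFS= read -r token
  (umask 077 && printf 'TUNNEL_TOKEN=%s\n' "$token" > .env)
  chmod 600 .env   # also tightens an .env that already existed
  grep -qxF .env .gitignore 2>/dev/null || printf '\n.env\n' >> .gitignore
)

# Hypothetical helper: make_certs <data-dir> <tunnel-domain>
make_certs() (
  set -e
  mkdir -p "$1"
  cd "$1"

  # Self-signed CA.
  printf '%s\n' \
    'basicConstraints=critical,CA:TRUE' \
    'keyUsage=critical,keyCertSign,cRLSign' \
    'subjectKeyIdentifier=hash' > ca.ext
  openssl genrsa -out ca.key 2048
  openssl req -new -key ca.key -subj '/CN=mcp-tunnel-ca' -out ca.csr
  openssl x509 -req -in ca.csr -signkey ca.key -days 3650 \
    -extfile ca.ext -out ca.crt

  # Server certificate signed by that CA, for the tunnel domain and its
  # wildcard.
  printf '%s\n' \
    'extendedKeyUsage=serverAuth' \
    'authorityKeyIdentifier=keyid,issuer' \
    "subjectAltName=DNS:$2,DNS:*.$2" > tls.ext
  openssl genrsa -out tls.key 2048
  openssl req -new -key tls.key -subj "/CN=$2" -out tls.csr
  openssl x509 -req -in tls.csr -CA ca.crt -CAkey ca.key -CAcreateserial \
    -days 90 -extfile tls.ext -out tls.crt
  chmod 644 tls.key
)
```

For example, run `make_certs ~/mcp-tunnel/data <your-tunnel-domain>`, then
confirm the chain from that directory with
`openssl verify -CAfile ca.crt tls.crt`.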

The command also includes a troubleshooting matrix (TLS handshake failures,
`routes` needing to be a map, `tls.key` permissions, config changes not being
hot-reloaded, upstream IP validation) and the operational basics for token
rotation and certificate renewal.
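
Two of those chores can be sketched as below: spotting a certificate that is
due for renewal, and restarting the proxy so an edited config takes effect.
`needs_renewal` and `reload_stack` are hypothetical helpers.

```bash
# Hypothetical helper: needs_renewal <cert> <days>
# Exit 0 if the cert expires within <days> (or OpenSSL can't parse it),
# 1 if it stays valid longer, 2 if the file is unreadable.
needs_renewal() {
  [ -r "$1" ] || return 2
  ! openssl x509 -in "$1" -noout -checkend "$(( $2 * 86400 ))" >/dev/null
}

# Hypothetical helper: reload_stack <deployment-dir>
# Config is not hot-reloaded, so restart the proxy.
reload_stack() (
  cd "$1" &&
    docker compose restart mcp-proxy
)
```

For example, `needs_renewal ~/mcp-tunnel/data/ca.crt 30 && echo "renew soon"`
flags a CA that expires within 30 days.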

**Usage** (`deployment-dir` defaults to `~/mcp-tunnel`):

```
/create-docker-mcp-tunnel
/create-docker-mcp-tunnel ~/work/my-tunnel
```

### Copying the CA certificate to another machine

You register the CA in the Console from a browser, which is often on a
different machine from the one running the stack (for example, the tunnel runs
in a remote homespace but you upload `ca.crt` from your laptop or devbox). Only
the **certificate** (`<deployment-dir>/data/ca.crt`, ~1 KB PEM) should leave
the host. Never copy `data/ca.key` or `data/tls.key`.

For a file this small, the simplest path is to print it and paste it into the
Console's certificate field directly:

```bash
cat <deployment-dir>/data/ca.crt   # default: ~/mcp-tunnel/data/ca.crt
```
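
Because `ca.crt` sits next to `ca.key` and `tls.key`, a stray tab-completion
can print a private key instead. A small guard such as this hypothetical
`print_cert` helper can catch that; it assumes PEM files with the standard
header lines.

```bash
# Hypothetical helper: print a PEM file only if it holds a certificate and
# no private key. Assumes standard PEM header lines.
print_cert() {
  if grep -q -- '-----BEGIN CERTIFICATE-----' "$1" &&
     ! grep -q 'PRIVATE KEY' "$1"; then
    cat "$1"
  else
    echo "refusing to print $1: not a plain certificate" >&2
    return 1
  fi
}
```

For example: `print_cert ~/mcp-tunnel/data/ca.crt`.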

To copy it as a file with `scp`, run the command from whichever machine can
SSH to the other (`scp` can't relay between two remotes). Pulling from a
homespace onto your devbox — if you've run `coder config-ssh`, the host is
`coder.<workspace>`:

```bash
scp coder.<workspace>:<deployment-dir>/data/ca.crt .
# generic form: scp <homespace-ssh-host>:~/mcp-tunnel/data/ca.crt .
```

Or push from the host to the devbox, if the host can reach it:

```bash
scp <deployment-dir>/data/ca.crt <user>@<devbox-host>:~/
```
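
Whichever way you copy it, comparing fingerprints on both machines is one way
to confirm the certificate arrived intact. This sketch uses a hypothetical
`cert_fingerprint` helper and assumes OpenSSL is also installed on the
receiving machine.

```bash
# Hypothetical helper: print the SHA-256 fingerprint of a PEM certificate.
# cut drops the "... Fingerprint=" label, whose case varies by OpenSSL version.
cert_fingerprint() {
  openssl x509 -in "$1" -noout -fingerprint -sha256 | cut -d= -f2
}
```

Run `cert_fingerprint ~/mcp-tunnel/data/ca.crt` on the host and
`cert_fingerprint ca.crt` on the devbox; the two lines should match. The
fingerprint covers the decoded certificate rather than the file bytes.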

## What gets built

A small container stack on your host:

| Container | Role |
|---|---|
| **mcp-proxy** | Anthropic's proxy. Terminates inner TLS with a certificate you control, validates upstream IPs, and routes by hostname. |
| **cloudflared** | The tunnel agent. Outbound-only to the Anthropic tunnel edge; shares the proxy's network namespace. |
| **hello-mcp** *(optional)* | A FastMCP sample server, only if you don't have an MCP server to expose yet. |

Once the stack is running, Claude can reach the routed server at
`https://<subdomain>.<your-tunnel-domain>/<path>`, with nothing on your host
listening on a public port.
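
To check that layout yourself, a rough sketch is to confirm that no container
publishes a port and that cloudflared has joined another container's network
namespace. `check_stack` is a hypothetical helper, and it assumes the agent's
Compose service is named `cloudflared`.

```bash
# Hypothetical helper: check_stack <deployment-dir>
check_stack() (
  cd "$1" || exit 1
  ids=$(docker compose ps -q)
  [ -n "$ids" ] || { echo "stack is not running" >&2; exit 1; }

  # `docker port` prints nothing for a container with no published ports.
  for id in $ids; do
    ports=$(docker port "$id")
    if [ -n "$ports" ]; then
      echo "published ports on $id: $ports" >&2
      exit 1
    fi
  done

  # A shared namespace shows up as "container:<id>".
  # Assumption: the service is named cloudflared.
  agent=$(docker compose ps -q cloudflared)
  mode=$(docker inspect -f '{{.HostConfig.NetworkMode}}' "$agent")
  case $mode in
    container:*) echo "ok" ;;
    *) echo "unexpected network mode: $mode" >&2; exit 1 ;;
  esac
)
```

The port check is deliberately strict: it also flags a port published only on
loopback.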

## Requirements

- Docker and Docker Compose.
- OpenSSL 1.1.1 or newer.
- A Claude Console role that can manage MCP tunnels.
- Outbound access to `api.anthropic.com:443` and to the tunnel edge on port
  7844 (TCP and UDP). No inbound ports are opened.
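
The machine-side requirements can be spot-checked with a sketch like this one,
which is not the command's own preflight. `openssl_ok` and `preflight` are
hypothetical helpers. It assumes the `docker compose` plugin form and an `nc`
that supports `-z` and `-w`, and it takes the tunnel edge host name as an
argument.

```bash
# Hypothetical helper: accept "openssl version" output for 1.1.1 or 3.x and up.
# LibreSSL output does not match and is rejected.
openssl_ok() {
  case $1 in
    "OpenSSL 1.1.1"* | "OpenSSL "[3-9].*) return 0 ;;
    *) return 1 ;;
  esac
}

# Hypothetical helper: preflight <tunnel-edge-host>
# Reports every failed check, then returns non-zero if any failed.
preflight() (
  failed=0
  docker compose version >/dev/null 2>&1 ||
    { echo "missing: docker compose"; failed=1; }
  openssl_ok "$(openssl version 2>/dev/null)" ||
    { echo "missing: OpenSSL 1.1.1 or newer"; failed=1; }
  # Assumption: nc supports -z (probe only) and -w (timeout in seconds).
  nc -z -w 5 api.anthropic.com 443 >/dev/null 2>&1 ||
    { echo "blocked: api.anthropic.com:443"; failed=1; }
  nc -z -w 5 "$1" 7844 >/dev/null 2>&1 ||
    { echo "blocked: $1:7844 (TCP)"; failed=1; }
  exit "$failed"
)
```

The probe covers TCP only. UDP has no handshake, so confirm UDP 7844 against
your firewall rules instead.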

## Scope and next steps

This plugin targets the **manual-credentials, single-host, local-testing**
path. For a hardened single-host deployment (non-root, read-only rootfs,
dropped capabilities), a Kubernetes deployment, or programmatic access via
[Workload Identity Federation](https://platform.claude.com/docs/en/manage-claude/workload-identity-federation),
see the official deployment guides:
[Deploy with Docker Compose](https://platform.claude.com/docs/en/agents-and-tools/mcp-tunnels/deploy-compose) and
[Deploy with Helm](https://platform.claude.com/docs/en/agents-and-tools/mcp-tunnels/deploy-helm).

## Author

Anthropic (support@anthropic.com)

## License

See `LICENSE`.
