---
description: Stand up an Anthropic MCP tunnel locally with Docker Compose so Claude can call a private MCP server (manual-credentials quickstart).
argument-hint: "[deployment-dir] (default: ./mcp-tunnel)"
allowed-tools: [Bash, Read, Write, Edit, AskUserQuestion]
---

# Create a Docker MCP tunnel

Drive the
[**MCP tunnels quickstart**](https://platform.claude.com/docs/en/agents-and-tools/mcp-tunnels/quickstart)
end to end: from zero to Claude calling a private MCP server through an
Anthropic-operated tunnel, using Docker Compose with manually supplied
credentials (the shortest path for local testing).

You are guiding the user through a mix of **local commands you run** and
**Console actions only they can do** (creating the tunnel, uploading the CA).
Be a careful operator: explain each step briefly, run the commands, check the
output, and stop with a clear diagnosis if something fails.

Deployment directory: use `$ARGUMENTS` if the user passed a path, otherwise
default to `./mcp-tunnel`. It appears below as `$DIR`; set `DIR` as a shell
variable before running any command that uses it.

## What you'll build

A container stack on the user's machine:

- **mcp-proxy**: Anthropic's proxy. Terminates the inner TLS handshake using
  a certificate the user controls, validates upstream IPs, and routes by
  hostname.
- **cloudflared**: the tunnel agent. Opens an outbound-only connection to the
  Anthropic tunnel edge and shares the proxy's network namespace.
- **hello-mcp** *(optional)*: a sample FastMCP server, used only if the user
  has no MCP server of their own to expose yet.

When it's up, the routed server is reachable from Claude at
`https://<subdomain>.<tunnel-domain>/<path>` with nothing listening on a public
port.

## Step 0 — Preflight

Run these and report what's missing before going further:

```bash
docker --version && docker compose version && openssl version
```

- Docker and Docker Compose are required, as is `openssl` 1.1.1 or later (the
  certificate commands use `-addext`, which first appeared in 1.1.1).
- Confirm the host has **outbound** access to `api.anthropic.com:443` and the
  tunnel edge (`198.41.192.0/19`, `2606:4700:a0::/44`) on **7844 TCP and UDP**.
  No inbound ports are opened.
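
The two requirements above can be probed directly. This is a minimal sketch,
assuming `nc` is installed; `supports_addext` and `probe_tcp` are hypothetical
helper names, and the probe covers TCP only, so UDP 7844 stays unverified.

```bash
# Hypothetical helper: feature-detect -addext instead of parsing version strings
supports_addext() {
  openssl req -help 2>&1 | grep -q -e '-addext'
}

# Hypothetical helper: try a TCP connect to host and port, print ok or FAIL.
# Assumes nc is installed. -z sends no data; -w sets a timeout in seconds
# (macOS nc may also need -G to bound the connect phase).
probe_tcp() {
  if nc -z -w 5 "${1}" "${2}" >/dev/null 2>&1; then
    echo "ok   ${1}:${2}"
  else
    echo "FAIL ${1}:${2}"
  fi
}
```

Run `probe_tcp api.anthropic.com 443`, then repeat it on port `7844` against an
edge address from the ranges above.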

If `docker compose` (v2) is unavailable but `docker-compose` (v1) exists, use
that and tell the user; the compose file is v2-compatible.
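
One way to apply that fallback consistently is a small wrapper. This is a
sketch; `compose` is a hypothetical function name, not part of Docker.

```bash
# Hypothetical wrapper: prefer Compose v2, fall back to v1, else fail
compose() {
  if docker compose version >/dev/null 2>&1; then
    docker compose "$@"
  elif command -v docker-compose >/dev/null 2>&1; then
    echo "note: using docker-compose (v1)" >&2
    docker-compose "$@"
  else
    echo "error: Docker Compose not found" >&2
    return 127
  fi
}
```

With it defined, `compose up -d` stands in for `docker compose up -d`.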

## Step 1 — Create the tunnel (Console — user action)

Tell the user to do this in the [Claude Console](https://console.anthropic.com)
(see [Create a tunnel](https://platform.claude.com/docs/en/agents-and-tools/mcp-tunnels/console#create-a-tunnel)):

1. Sidebar → **Manage → MCP tunnels** → **New tunnel**. Give it a name.
2. Leave **Set up programmatic access** **off** — this quickstart uses manual
   credentials.
3. Open the tunnel. From the **Connection** section copy two values:
   - **Domain** — looks like `abcd1234.tunnel.anthropic.com`
   - **Token** — click the eye icon, then copy

Then ask the user, via AskUserQuestion or a direct prompt, for the **Domain**.
**Do not ask them to paste the Token into the chat.** The token is a secret
that authenticates the outbound tunnel connection; keep it out of the
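transcript. Instead, tell them you will create a `$DIR/.env` file for them to
paste the token into themselves (Step 3). Alternatively, have them run
`export TUNNEL_TOKEN='eyJ...'` in the shell you'll run compose from; in that
case leave `TUNNEL_TOKEN` out of `.env`, because sourcing the file in Step 3
would overwrite the exported value with the placeholder.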

Record the domain as `TUNNEL_DOMAIN` for the steps below.
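
The domain ends up in the certificate and the proxy config, so it is worth a
quick sanity check first. This sketch assumes every tunnel domain follows the
`<id>.tunnel.anthropic.com` shape of the example above;
`looks_like_tunnel_domain` is a hypothetical helper.

```bash
# Hypothetical helper. Assumption: one lowercase label before
# .tunnel.anthropic.com, with no scheme, port, or path attached.
looks_like_tunnel_domain() {
  printf '%s\n' "${1}" | grep -Eq '^[a-z0-9-]+\.tunnel\.anthropic\.com$'
}
```

Treat a mismatch as a reason to re-confirm the value with the user, not as a
hard failure.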

## Step 2 — Deployment directory

```bash
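mkdir -p "$DIR"/{config,data}
# Make DIR absolute so later "$DIR/..." paths still resolve after this cd
DIR="$(cd "$DIR" && pwd)"
cd "$DIR"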
```

## Step 3 — Credentials file

Create `$DIR/.env` (compose auto-loads it; this survives reboots, unlike a
shell `export`). Write `TUNNEL_DOMAIN` yourself; leave a placeholder for the
secret and have the **user** fill it in:

```
TUNNEL_DOMAIN=<the domain from step 1>
TUNNEL_TOKEN=PASTE_TUNNEL_TOKEN_HERE
```
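
A minimal sketch for writing that file, using a hypothetical `write_env`
helper. It creates the file private from the start and leaves an existing
`.env` alone, so a rerun cannot wipe a token the user already pasted.

```bash
# Hypothetical helper. Args: deployment dir, tunnel domain
write_env() {
  local file="${1}/.env"
  if [ -e "$file" ]; then
    echo "keeping existing $file"
    return 0
  fi
  # umask 077 in a subshell creates the file with mode 600
  (
    umask 077
    printf 'TUNNEL_DOMAIN=%s\nTUNNEL_TOKEN=PASTE_TUNNEL_TOKEN_HERE\n' "${2}" > "$file"
  )
}
```

Call it as `write_env "$DIR" abcd1234.tunnel.anthropic.com`, substituting the
real domain.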

Then lock it down and make sure it never gets committed:

```bash
chmod 600 "$DIR/.env"
printf '.env\ndata/\n' > "$DIR/.gitignore"
```

Pause and have the user replace `PASTE_TUNNEL_TOKEN_HERE` with the real token
(tell them the exact file path). Verify it's set without printing it:

```bash
cd "$DIR" && grep -q '^TUNNEL_TOKEN=eyJ' .env && echo "token looks set" || echo "token NOT set — edit .env"
```

Load `.env` into this shell so the openssl and config steps can use
`TUNNEL_DOMAIN`:

```bash
cd "$DIR" && set -a && . ./.env && set +a && echo "domain: $TUNNEL_DOMAIN"
```

## Step 4 — Generate the CA and server certificate

The proxy terminates an inner TLS handshake using a certificate signed by a CA
the user controls. Generate both (Linux/macOS shown; the
[quickstart](https://platform.claude.com/docs/en/agents-and-tools/mcp-tunnels/quickstart)
also has a Windows PowerShell variant — offer it if the user is on Windows):

```bash
cd "$DIR"

openssl req -x509 -newkey rsa:2048 -nodes \
  -keyout data/ca.key -out data/ca.crt \
  -days 3650 -subj "/CN=mcp-tunnel-ca" \
  -addext "basicConstraints=critical,CA:TRUE" \
  -addext "keyUsage=critical,keyCertSign,cRLSign" \
  -addext "subjectKeyIdentifier=hash"

cat > data/tls.ext <<EOF
subjectAltName = DNS:${TUNNEL_DOMAIN},DNS:*.${TUNNEL_DOMAIN}
authorityKeyIdentifier = keyid,issuer
extendedKeyUsage = serverAuth
EOF

openssl req -newkey rsa:2048 -nodes \
  -keyout data/tls.key -out /tmp/server.csr \
  -subj "/CN=${TUNNEL_DOMAIN}"
openssl x509 -req -in /tmp/server.csr \
  -CA data/ca.crt -CAkey data/ca.key -CAcreateserial \
  -out data/tls.crt -days 90 -extfile data/tls.ext

chmod 644 data/tls.key
```

Why these flags: the explicit `-addext` extensions make the CA satisfy the
tunnel's [certificate requirements](https://platform.claude.com/docs/en/agents-and-tools/mcp-tunnels/reference#certificate-requirements)
regardless of distro `openssl.cnf` defaults;
`-extfile` (not `-copy_extensions`, which is OpenSSL 3.0+ only) keeps this
working on OpenSSL 1.1.x and adds the `AuthorityKeyIdentifier` the proxy
requires. `chmod 644 data/tls.key` is **required**: openssl writes the key
`0600` but the proxy container runs as a non-root user and must read it.

`data/tls.key` and `data/ca.key` are sensitive — they live under `data/`,
which the `.gitignore` from Step 3 already excludes.
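
Checking the output now can catch the certificate mistakes that otherwise show
up later as TLS handshake failures. This sketch (`check_certs` is a
hypothetical helper) covers the chain, the wildcard SAN, and the key pairing;
it is not the full list of certificate requirements.

```bash
# Hypothetical helper. Args: data dir, tunnel domain
check_certs() {
  local d="${1}" domain="${2:-}"
  [ -n "$domain" ] || { echo "domain is empty"; return 1; }

  # The server cert must chain to the CA and be within its validity period
  openssl verify -CAfile "$d/ca.crt" "$d/tls.crt" >/dev/null 2>&1 ||
    { echo "chain check failed"; return 1; }

  # The SAN must include the wildcard for this tunnel domain
  openssl x509 -in "$d/tls.crt" -noout -text | grep -qF "DNS:*.$domain" ||
    { echo "wildcard SAN missing"; return 1; }

  # The cert and the private key must share the same public key
  [ "$(openssl x509 -in "$d/tls.crt" -noout -pubkey)" = \
    "$(openssl pkey -in "$d/tls.key" -pubout)" ] ||
    { echo "key does not match cert"; return 1; }

  echo "certs ok"
}
```

Run `check_certs "$DIR/data" "$TUNNEL_DOMAIN"`; it prints no key material.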

## Step 5 — Register the CA (Console — user action)

Have the user open the tunnel detail page, scroll to **Certificates** →
**Add certificate**
(see [Add a CA certificate](https://platform.claude.com/docs/en/agents-and-tools/mcp-tunnels/console#add-a-ca-certificate)),
and upload `$DIR/data/ca.crt`. If they would rather paste its contents, print
it with `cat data/ca.crt` so they can copy it. The tunnel status flips to
**Active** once a certificate is registered; until then the tunnel does not
appear in the agent picker.

Wait for the user to confirm the tunnel shows **Active** before continuing.

## Step 6 — Choose the upstream MCP server

Ask the user (AskUserQuestion):

- **"I have an MCP server already"**: get its address as `scheme://host:port`
  (port mandatory, no path; the proxy rejects a path in the upstream value at
  config load). It must be reachable from the proxy container and resolve to
  an RFC1918 private address (`10/8`, `172.16/12`, `192.168/16`); the proxy
  refuses public and loopback upstreams by default (SSRF protection). If it
  runs as a Compose service, add it to the compose file so it shares the
  network. If it runs as a host process, see the `host.docker.internal` row in
  Troubleshooting. Pick a route subdomain with the user (e.g. `wiki`).
- **"Use the sample server"**: scaffold the FastMCP `hello-server` below as a
  Compose service named `hello-mcp`, with route subdomain `echo`.
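
The upstream rules above can be pre-checked before they reach the proxy. This
is a rough approximation, not the proxy's own validation: both helper names are
hypothetical, and it assumes `http`/`https` schemes and IPv4 addresses.

```bash
# Hypothetical helper. Assumes scheme is http or https; requires a port, no path
valid_upstream() {
  printf '%s\n' "${1}" | grep -Eq '^https?://[A-Za-z0-9._-]+:[0-9]+$'
}

# Hypothetical helper: match a dotted IPv4 address against the RFC1918 ranges
is_rfc1918() {
  case "${1}" in
    10.* | 192.168.*) return 0 ;;
    # 172.16/12 spans 172.16.x.x through 172.31.x.x
    172.1[6-9].* | 172.2[0-9].* | 172.3[01].*) return 0 ;;
    *) return 1 ;;
  esac
}
```

Pass `is_rfc1918` the address the hostname resolves to from inside the Compose
network, which can differ from what the host resolves.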

### Sample server (only if chosen)

Write `$DIR/hello_server.py`:

```python
from mcp.server.fastmcp import FastMCP

mcp = FastMCP("hello-server", host="0.0.0.0", port=9000)


@mcp.tool()
def hello(name: str = "world") -> str:
    """Say hello to someone."""
    return f"Hello, {name}!"


if __name__ == "__main__":
    mcp.run(transport="streamable-http")
```

## Step 7 — Proxy config

Write `$DIR/config/mcp-proxy.yaml`. `tunnel_domain` is **required** (the
proxy strips it from the incoming hostname to find the subdomain in `routes`).
`routes` is a **flat map** subdomain → upstream URL, *not* a list:

```yaml
listen_addr: ":8080"
log_level: info
tunnel_domain: <TUNNEL_DOMAIN>
tls:
  cert_file: /data/tls.crt
  key_file: /data/tls.key
routes:
  echo: http://hello-mcp:9000
```

Substitute the real `TUNNEL_DOMAIN`. Replace the `routes:` block with the
user's chosen subdomain → upstream if they brought their own server (e.g.
`wiki: http://wiki-mcp.internal:8080`). You can keep multiple routes.
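
Generating the file avoids a leftover `<TUNNEL_DOMAIN>` placeholder and keeps
`routes` a flat map. A minimal sketch that emits only the keys shown above;
`render_proxy_config` and its `subdomain=upstream` argument format are
hypothetical.

```bash
# Hypothetical helper. Args: tunnel domain, then subdomain=upstream pairs
render_proxy_config() {
  local domain="${1}" pair
  shift
  cat <<EOF
listen_addr: ":8080"
log_level: info
tunnel_domain: $domain
tls:
  cert_file: /data/tls.crt
  key_file: /data/tls.key
routes:
EOF
  # One indented "key: value" line per route (a map entry, not a list item)
  for pair in "$@"; do
    printf '  %s: %s\n' "${pair%%=*}" "${pair#*=}"
  done
}
```

For the sample server:
`render_proxy_config "$TUNNEL_DOMAIN" echo=http://hello-mcp:9000 > "$DIR/config/mcp-proxy.yaml"`.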

## Step 8 — Compose file

Write `$DIR/docker-compose.yaml`. Images are pinned by digest:

```yaml
services:
  mcp-proxy:
    image: us-docker.pkg.dev/anthropic-public-registry/images/mcp-proxy@sha256:6b9adedbf2763143ec72f106ecaf0ce7fd3294e89b208f54a1db97a33d14c5ba
    command: ["-config", "/etc/mcp-proxy/config.yaml"]
    volumes:
      - ./config/mcp-proxy.yaml:/etc/mcp-proxy/config.yaml:ro
      - ./data:/data:ro
    restart: unless-stopped

  cloudflared:
    image: cloudflare/cloudflared@sha256:6b599ca3e974349ead3286d178da61d291961182ec3fe9c505e1dd02c8ac31b0
    command: tunnel --no-autoupdate run --url http://localhost:8080
    environment:
      - TUNNEL_TOKEN
    network_mode: "service:mcp-proxy"
    restart: unless-stopped
```

`--url http://localhost:8080` is **required** in the manual flow: no ingress
rules are pushed server-side, so without it cloudflared answers every request
with a 503. `network_mode: "service:mcp-proxy"` puts cloudflared in the proxy's
network namespace, so `localhost:8080` reaches the proxy.
`environment: - TUNNEL_TOKEN` (no value) passes the variable through from
`.env`.

If the sample server was chosen, append this service under `services:`:

```yaml
  hello-mcp:
    image: python:3.13-slim
    working_dir: /app
    volumes:
      - ./hello_server.py:/app/hello_server.py:ro
    command: sh -c "pip install --quiet mcp && python hello_server.py"
    restart: unless-stopped
```

If the user brought their own server *and* it's containerized, add its service
here too so it shares the Compose network with the proxy.
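
Before starting anything, the assembled file can be validated. This sketch
(`check_compose` is a hypothetical helper) assumes it runs from `$DIR`. It
avoids a bare `docker compose config`, which prints resolved environment values
and would put the token in the transcript.

```bash
# Hypothetical helper. Assumes the current directory holds docker-compose.yaml
check_compose() {
  local services svc
  # --quiet validates without printing the resolved file
  docker compose config --quiet || return 1
  # --services prints only service names, one per line
  services="$(docker compose config --services)" || return 1
  for svc in mcp-proxy cloudflared; do
    printf '%s\n' "$services" | grep -qx "$svc" ||
      { echo "missing service: $svc"; return 1; }
  done
  echo "compose ok"
}
```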

(For a hardened single-host deployment — non-root user, read-only rootfs,
`cap_drop: ALL`, `no-new-privileges` — point the user at
[Deploy with Docker Compose](https://platform.claude.com/docs/en/agents-and-tools/mcp-tunnels/deploy-compose);
this quickstart keeps it minimal for fast local testing.)

## Step 9 — Start and verify

```bash
cd "$DIR" && docker compose up -d
sleep 5
docker compose logs mcp-proxy | grep -i "route configured"
docker compose logs cloudflared | grep -i "Registered tunnel connection"
```

Expect one `route configured` line per route and **four**
`Registered tunnel connection` lines. Containers take a few seconds; rerun the
log greps if they come back empty (don't conclude failure on the first empty
result). If they stay empty, go to Troubleshooting.
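
The retry can be written as a bounded poll instead of a fixed `sleep`. A
minimal sketch; `wait_for_log` is a hypothetical helper, and the 2-second
interval and 30-attempt default are arbitrary assumptions.

```bash
# Hypothetical helper. Args: service, log pattern, minimum count, [attempts]
wait_for_log() {
  local n=0 count
  while [ "$n" -lt "${4:-30}" ]; do
    # grep -c exits non-zero on zero matches, so tolerate that status
    count="$(docker compose logs "${1}" 2>&1 | grep -ci "${2}" || true)"
    if [ "$count" -ge "${3}" ]; then
      return 0
    fi
    n=$((n + 1))
    sleep 2  # assumed poll interval
  done
  echo "timed out waiting for: ${2}" >&2
  return 1
}
```

For example, `wait_for_log cloudflared "Registered tunnel connection" 4`. Logs
accumulate across restarts of the same container, so older lines also count.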

## Step 10 — Call it from Claude

Tell the user both options:

**Managed Agents (Console):** **Managed Agents → Sessions** → new session →
agent picker **Create new agent** → **+ MCP Server** → select the tunnel →
**Subdomain** = the route (`echo` for the sample), **Path** = `mcp` (FastMCP
`streamable-http` serves at `/mcp`). With the sample server, ask: *"Use the
hello tool to greet tunnel."* Expect a tool call and its result.

**Messages API:** the host is `<subdomain>.<tunnel-domain>`; the path is
whatever the upstream serves (`/mcp` for FastMCP). Set `ANTHROPIC_API_KEY` to
an API key for the workspace the tunnel was created in. The request below
targets the sample `echo` route.

```bash
curl https://api.anthropic.com/v1/messages \
  -H "Content-Type: application/json" \
  -H "x-api-key: $ANTHROPIC_API_KEY" \
  -H "anthropic-version: 2023-06-01" \
  -H "anthropic-beta: mcp-client-2025-11-20" \
  -d "{
    \"model\": \"claude-opus-4-7\",
    \"max_tokens\": 1024,
    \"mcp_servers\": [{\"type\": \"url\", \"name\": \"echo\", \"url\": \"https://echo.${TUNNEL_DOMAIN}/mcp\"}],
    \"tools\": [{\"type\": \"mcp_toolset\", \"mcp_server_name\": \"echo\"}],
    \"messages\": [{\"role\": \"user\", \"content\": \"call hello with name=tunnel\"}]
  }"
```
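
For a route other than `echo`, the same request body can be built without the
escaped quotes. This sketch reuses the fields above; `build_request` and its
prompt text are hypothetical, and it assumes the arguments contain no
characters that need JSON escaping.

```bash
# Hypothetical helper. Args: route subdomain, tunnel domain, upstream path.
# Assumption: arguments are plain hostname/path text (no quotes or backslashes).
build_request() {
  cat <<EOF
{
  "model": "claude-opus-4-7",
  "max_tokens": 1024,
  "mcp_servers": [{"type": "url", "name": "${1}", "url": "https://${1}.${2}/${3}"}],
  "tools": [{"type": "mcp_toolset", "mcp_server_name": "${1}"}],
  "messages": [{"role": "user", "content": "List the tools you can call."}]
}
EOF
}
```

Pipe `build_request wiki "$TUNNEL_DOMAIN" mcp` into the same `curl` command,
replacing the inline body with `-d @-`.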

The tunnel carries encrypted traffic but does **not** authenticate to the
upstream. If the upstream MCP server requires its own auth, the user supplies
it the same as for any other MCP server.

## Troubleshooting (diagnose in this order)

| Symptom | Cause | Fix |
|---|---|---|
| Caller sees HTTP 500; cloudflared logs `No ingress rules were defined` | cloudflared has no local target | Ensure `--url http://localhost:8080` and `network_mode: "service:mcp-proxy"` are both present, then `docker compose up -d` |
| Proxy exits `cannot unmarshal !!seq into map[string]string` | `routes` written as a YAML list | Use `routes: { name: http://host:port }`, not a list of objects |
| Proxy exits `open /data/tls.key: permission denied` | key is `0600`, proxy runs non-root | `chmod 644 data/tls.key` |
| Proxy logs `no route for host` (caller gets `502 No route configured for host`) | `tunnel_domain` missing or wrong | Set it to the exact domain on the tunnel detail page; then **restart the proxy** (next row) |
| Edited config but nothing changed | proxy does **not** hot-reload `config.yaml` (only `tls.cert_file`) | `docker compose restart mcp-proxy` — `up -d` alone won't recreate it on a file-content change |
| `tls handshake failed ... unknown certificate authority` | CA not registered/revoked on this tunnel | Re-upload `data/ca.crt` in the Console (Step 5) |
| `tls handshake failed ... bad certificate` | server cert SAN ≠ `*.<tunnel-domain>`, or expired | Regenerate the server cert (Step 4) with the correct `TUNNEL_DOMAIN` |
| `IP validation failed: <ip> is not a private address` | upstream resolves outside RFC1918 (e.g. `127.0.0.1`, public IP) | Run the upstream as a Compose service on the proxy's network; or narrow `upstream.allowed_ips` deliberately (avoid `0.0.0.0/0` outside local testing) |
| `dial tcp ...: connect: connection refused` for `host.docker.internal` | rootless Docker can't reach the host netns | Run the MCP server as a Compose service instead of a host process |
| HTTP 502, no `request started` in proxy log | cloudflared hadn't finished registering, or a rolling update is in progress | Wait for four `Registered tunnel connection` lines and retry |
| Tunnel missing from agent **+ MCP Server** picker | no active certificate, or wrong workspace | Register a CA cert (Step 5); open the session in the tunnel's workspace |
| `curl https://<proxy>:8080` fails with `wrong version number` | expected: the listener is plaintext WebSocket, and TLS runs inside the WebSocket stream | Don't curl the proxy directly; verify via Managed Agent or Messages API |

`docker compose logs cloudflared` (token/edge reachability) and
`docker compose logs mcp-proxy` (config/cert/routing) are the two primary
diagnostics. Check the outbound connection first, then the inner TLS handshake,
then upstream routing. See
[Troubleshooting](https://platform.claude.com/docs/en/agents-and-tools/mcp-tunnels/troubleshooting)
for additional cases.
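
The log-based rows of the table can be sketched as a first-pass filter.
`triage` is a hypothetical helper that matches only the messages quoted above,
in table order, and assumes the wording in the logs is unchanged.

```bash
# Hypothetical helper: read logs on stdin, print the first matching fix.
# Assumes the log messages match the table text verbatim.
triage() {
  case "$(cat)" in
    *'No ingress rules were defined'*) echo "check --url and network_mode" ;;
    *'cannot unmarshal'*)              echo "make routes a map, not a list" ;;
    *'tls.key: permission denied'*)    echo "chmod 644 data/tls.key" ;;
    *'no route for host'*)             echo "fix tunnel_domain, restart mcp-proxy" ;;
    *'unknown certificate authority'*) echo "re-upload data/ca.crt" ;;
    *'bad certificate'*)               echo "regenerate the server cert" ;;
    *'is not a private address'*)      echo "use an RFC1918 upstream" ;;
    *'connection refused'*)            echo "check the upstream is reachable from the proxy" ;;
    *)                                 echo "no known pattern; read the logs" ;;
  esac
}
```

Use it as `docker compose logs mcp-proxy cloudflared 2>&1 | triage`, and treat
the result as a hint, since an old log line can match after the cause is fixed.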

## Operational notes (mention briefly, don't run unprompted)

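- **Token rotation:** Console → **Rotate token** invalidates the old token
  immediately. Update `TUNNEL_TOKEN` in `.env` and run
  `docker compose up -d cloudflared`. If the old token is still exported in
  that shell (Step 3 loads it), `unset TUNNEL_TOKEN` first, because shell
  values override `.env`.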
- **Cert renewal:** the server cert is valid 90 days. Re-sign with the same CA
  (the registered CA doesn't change) and replace `data/tls.crt`; the proxy
  polls and reloads it, no restart needed.
- **Config changes always need** `docker compose restart mcp-proxy`.
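
If the user asks for a renewal, the re-sign might look like this sketch.
`renew_server_cert` is a hypothetical helper. It needs the Step 4 files in
`data/` and reuses the existing server key rather than rotating it.

```bash
# Hypothetical helper. Args: data dir, tunnel domain
renew_server_cert() {
  local d="${1}" domain="${2}"

  # New CSR from the existing key
  openssl req -new -key "$d/tls.key" -subj "/CN=$domain" \
    -out "$d/renew.csr" || return 1

  # Same CA, extensions, and 90-day lifetime as Step 4; replaces tls.crt
  openssl x509 -req -in "$d/renew.csr" \
    -CA "$d/ca.crt" -CAkey "$d/ca.key" -CAcreateserial \
    -days 90 -extfile "$d/tls.ext" -out "$d/tls.crt" || return 1

  rm -f "$d/renew.csr"
}
```

Call it as `renew_server_cert "$DIR/data" "$TUNNEL_DOMAIN"`.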

## Wrap up

Summarize the deployment directory, the configured route(s), the tunnel domain,
and the exact URL at which Claude reaches the server. Remind the user that the
token in `$DIR/.env` (chmod 600, gitignored) is a live secret and that this is
a local-testing setup. Point them at
[Deploy with Docker Compose](https://platform.claude.com/docs/en/agents-and-tools/mcp-tunnels/deploy-compose) /
[Deploy with Helm](https://platform.claude.com/docs/en/agents-and-tools/mcp-tunnels/deploy-helm)
for a hardened or programmatic-access deployment.
